Commercial Customers
API, Console, Team & Enterprise plans
30 articles
- I have a zero data retention agreement with Anthropic. What products does it apply to?
- Is my data used for model training?
- How do you use personal data in model training?
- How long do you store my organization’s data?
- Where are your servers located? Do you host your models on EU servers?
- What personal data will be processed by the computer use feature?
- What personal data is collected when using dictation in the Claude mobile apps?
- Configure custom data retention controls for Enterprise plans
- How does Clio analyze usage patterns while protecting user data?
- Does Claude use my team members’ location?
- Data retention practices for Covered Models
- What is Anthropic’s policy for handling governmental requests for user information?
- Why am I receiving an “Output blocked by content filtering policy” error?
- I think a user is infringing my copyright. How do I report it?
- How do I view and sign your Data Processing Addendum (DPA)?
- Does Anthropic crawl data from the web, and how can site owners block the crawler?
