Consumers
Claude Free, Pro & Max plans
28 articles
- How long do you store my data?
- How do you use personal data in model training?
- Is my data used for model training?
- What personal data is collected when using dictation on the Claude mobile apps?
- How does Anthropic protect the personal data of Claude users?
- How does Clio analyze usage patterns while protecting user data?
- Does Claude use my location?
- Updates to our Acceptable Use Policy (now “Usage Policy”), Consumer Terms of Service, and Privacy Policy
- Consumer Terms of Service updates
- Terms of Service updates
- Why am I receiving an “Output blocked by content filtering policy” error?
- I think a user is infringing my copyright. How do I report it?
- Updates to our Privacy Policy
- Can you delete data sent via Claude?
- What is Anthropic’s policy for handling governmental requests for user information?
- Deleting Claude accounts
- Export your Claude data
- Share and unshare chats
- How can I delete or rename a conversation?
- How do I change my model improvement privacy settings?
- Privacy rights requests relating to Anthropic’s training data
